# Client Showcase
Source: https://agentskills.io/clients

Agent products that support the Agent Skills format.
