# Agent Skills Overview
Source: https://agentskills.io/home

A standardized way to give AI agents new capabilities and expertise.

## What are Agent Skills?

Agent Skills are a lightweight, open format for extending AI agent capabilities with specialized knowledge and workflows.

At its core, a skill is a folder containing a `SKILL.md` file. This file includes metadata (`name` and `description`, at minimum) and instructions that tell an agent how to perform a specific task. Skills can also bundle scripts, reference materials, templates, and other resources.

```
my-skill/
├── SKILL.md          # Required: metadata + instructions
├── scripts/          # Optional: executable code
├── references/       # Optional: documentation
├── assets/           # Optional: templates, resources
└── ...               # Any additional files or directories
```
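To make the layout concrete, here is a minimal sketch that creates such a folder and checks for the two required metadata fields. It assumes the metadata sits in a `---`-delimited YAML header at the top of `SKILL.md` (check the specification for the exact rules). The `release-notes` skill and the helpers `scaffold_skill` and `missing_fields` are hypothetical.

```python
import tempfile
from pathlib import Path

REQUIRED_FIELDS = ("name", "description")

# Hypothetical skill. Assumption: metadata lives in a `---`-delimited header,
# and the instructions follow it as ordinary Markdown.
SKILL_MD = """\
---
name: release-notes
description: Draft release notes from a list of merged changes.
---

# Release notes

1. Group the changes by type (feature, fix, other).
2. Write one sentence per change.
"""


def scaffold_skill(root: Path, name: str, skill_md: str) -> Path:
    """Hypothetical helper: create the skill folder and its optional subfolders."""
    skill_dir = root / name
    for optional in ("scripts", "references", "assets"):
        (skill_dir / optional).mkdir(parents=True, exist_ok=True)
    (skill_dir / "SKILL.md").write_text(skill_md, encoding="utf-8")
    return skill_dir


def missing_fields(skill_md: str) -> list[str]:
    """Hypothetical helper: list required fields absent from the header.

    Only handles flat `key: value` lines; it is not a full YAML parser.
    """
    lines = skill_md.splitlines()
    if not lines or lines[0] != "---" or "---" not in lines[1:]:
        return list(REQUIRED_FIELDS)  # No header at all
    header = lines[1:lines.index("---", 1)]
    keys = {line.split(":", 1)[0].strip() for line in header if ":" in line}
    return [field for field in REQUIRED_FIELDS if field not in keys]


with tempfile.TemporaryDirectory() as tmp:
    skill = scaffold_skill(Path(tmp), "release-notes", SKILL_MD)
    layout = sorted(p.name for p in skill.iterdir())
    print(layout)  # ['SKILL.md', 'assets', 'references', 'scripts']
    print(missing_fields((skill / "SKILL.md").read_text(encoding="utf-8")))  # []
```

The sketch creates all three optional folders for illustration; a folder containing only `SKILL.md` is already a skill.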

## Why Agent Skills?

Agents are increasingly capable, but they often lack the context needed to do real work reliably. Skills close this gap by packaging procedural knowledge and company-, team-, and user-specific context into portable, version-controlled folders that agents load on demand. This provides:

* **Domain expertise**: Capture specialized knowledge (from legal review processes to data analysis pipelines to presentation formatting) as reusable instructions and resources.
* **Repeatable workflows**: Turn multi-step tasks into consistent, auditable procedures.
* **Cross-product reuse**: Build a skill once and use it across any skills-compatible agent.

## How do Agent Skills work?

Agents load skills through **progressive disclosure**, in three stages:

1. **Discovery**: At startup, agents load only the name and description of each available skill, just enough to know when it might be relevant.

2. **Activation**: When a task matches a skill's description, the agent reads the full `SKILL.md` instructions into context.

3. **Execution**: The agent follows the instructions, optionally executing bundled code or loading referenced files as needed.
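The three stages can be sketched as a small loader. This is an illustration under stated assumptions, not how any particular client works: it assumes a flat `key: value` header delimited by `---`, and it swaps in simple word overlap for the agent's own judgment of whether a task matches a description. `SkillEntry`, `discover`, `activate`, `load_resource`, and both sample skills are hypothetical.

```python
import re
import tempfile
from dataclasses import dataclass
from pathlib import Path
from typing import Optional


@dataclass
class SkillEntry:  # Hypothetical catalog record
    name: str
    description: str
    path: Path


def discover(root: Path) -> list[SkillEntry]:
    """Stage 1: keep only each skill's name and description."""
    entries = []
    for skill_md in sorted(root.glob("*/SKILL.md")):
        meta = {}
        with skill_md.open(encoding="utf-8") as f:
            if f.readline().strip() != "---":  # Assumed header delimiter
                continue
            for line in f:
                if line.strip() == "---":
                    break  # Stop before the instructions
                key, _, value = line.partition(":")
                meta[key.strip()] = value.strip()
        if "name" in meta and "description" in meta:
            entries.append(SkillEntry(meta["name"], meta["description"], skill_md.parent))
    return entries


def words(text: str) -> set[str]:
    # Ignore words of three letters or fewer, such as "a" and "for".
    return {w for w in re.findall(r"[a-z]+", text.lower()) if len(w) > 3}


def activate(task: str, entries: list[SkillEntry]) -> Optional[tuple[SkillEntry, str]]:
    """Stage 2: read the full SKILL.md of the best match, if there is one."""
    # Assumption: word overlap stands in for the agent's relevance judgment.
    best = max(entries, key=lambda e: len(words(task) & words(e.description)), default=None)
    if best is None or not (words(task) & words(best.description)):
        return None
    return best, (best.path / "SKILL.md").read_text(encoding="utf-8")


def load_resource(entry: SkillEntry, relative: str) -> str:
    """Stage 3: read a bundled file only when the instructions call for it."""
    target = (entry.path / relative).resolve()
    if not target.is_relative_to(entry.path.resolve()):
        raise ValueError("resource must stay inside the skill folder")
    return target.read_text(encoding="utf-8")


with tempfile.TemporaryDirectory() as tmp:
    root = Path(tmp)
    samples = {  # Hypothetical skills
        "contract-review": "Review a contract for risky clauses.",
        "slide-format": "Format slides for a presentation.",
    }
    for name, desc in samples.items():
        (root / name / "references").mkdir(parents=True)
        (root / name / "references" / "notes.md").write_text(f"Notes for {name}", encoding="utf-8")
        (root / name / "SKILL.md").write_text(
            f"---\nname: {name}\ndescription: {desc}\n---\nSee references/notes.md.\n",
            encoding="utf-8",
        )

    catalog = discover(root)
    chosen, instructions = activate("Review this vendor contract", catalog)
    reference = load_resource(chosen, "references/notes.md")
    print(chosen.name)  # contract-review
    print(reference)    # Notes for contract-review
```

In this run, the `slide-format` skill contributes only its name and description; its instructions and reference file are never loaded into the result.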

Because full instructions load only when a task calls for them, agents can keep many skills on hand with a small context footprint.
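A rough estimate shows why the footprint stays small. The symbols and numbers here are illustrative assumptions, not measured values: $N$ installed skills, $m$ tokens for an average name plus description, $s$ tokens for an average full `SKILL.md`, and $k$ skills activated for the current task. Bundled files read during execution are ignored.

$$
C_{\text{load all}} = N s, \qquad C_{\text{progressive}} = N m + k s
$$

With hypothetical values $N = 50$, $m = 100$, $s = 2000$, and $k = 1$:

$$
C_{\text{load all}} = 50 \cdot 2000 = 100{,}000, \qquad C_{\text{progressive}} = 50 \cdot 100 + 1 \cdot 2000 = 7{,}000
$$

Under these assumptions, each additional installed skill costs $m$ tokens rather than $s$ until a task actually needs it.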

## Where can I use Agent Skills?

Many AI tools and agentic clients support Agent Skills. See the [Client Showcase](/clients) to explore some of them!

## Open development

The Agent Skills format was originally developed by [Anthropic](https://www.anthropic.com/) and released as an open standard. It has since been adopted by a growing number of agent products and is open to contributions from the broader ecosystem.

Come join the discussion on [GitHub](https://github.com/agentskills/agentskills) or [Discord](https://discord.gg/MKPE9g8aUy)!

## Get started with Agent Skills

* **[Quickstart](/skill-creation/quickstart)**: Create your first Agent Skill and see it in action.
* **[Specification](/specification)**: The complete format specification for Agent Skills.