# Specification
Source: https://agentskills.io/specification

The complete format specification for Agent Skills.

## Directory structure

A skill is a directory containing, at minimum, a `SKILL.md` file:

```
skill-name/
├── SKILL.md          # Required: metadata + instructions
├── scripts/          # Optional: executable code
├── references/       # Optional: documentation
├── assets/           # Optional: templates, resources
└── ...               # Any additional files or directories
```
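
Because `SKILL.md` is the only required file, a client can discover skills by looking for it. The following is a minimal sketch, assuming all skills sit directly under one parent directory; that layout and the `find_skills` helper are hypothetical, not part of the spec.

```python
from pathlib import Path


def find_skills(root: Path) -> list[Path]:
    """Hypothetical helper: list subdirectories of `root` that contain SKILL.md."""
    # Assumption: skills are immediate children of `root` (no recursive search).
    return sorted(
        entry
        for entry in root.iterdir()
        if entry.is_dir() and (entry / "SKILL.md").is_file()
    )
```

Directories without a `SKILL.md` file are skipped, whatever else they contain.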

## `SKILL.md` format

The `SKILL.md` file must contain YAML frontmatter followed by Markdown content.
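
To show how the two parts fit together, here is a minimal sketch that separates them. It assumes the frontmatter is enclosed by `---` lines, as in the examples in this spec. The `split_skill_md` helper is hypothetical and leaves YAML parsing to a YAML library.

```python
def split_skill_md(text: str) -> tuple[str, str]:
    """Hypothetical helper: return (frontmatter, body) as raw strings."""
    lines = text.splitlines()
    # Assumption: the first line of the file is the opening '---' delimiter.
    if not lines or lines[0].rstrip() != "---":
        raise ValueError("SKILL.md must start with a '---' line")
    for i, line in enumerate(lines[1:], start=1):
        # The first unindented '---' after the opening one closes the frontmatter.
        if line.rstrip() == "---":
            return "\n".join(lines[1:i]), "\n".join(lines[i + 1:])
    raise ValueError("frontmatter has no closing '---' line")
```

Stopping at the first closing delimiter keeps any `---` horizontal rules in the Markdown body intact.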

### Frontmatter

| Field | Required | Constraints |
| - | - | - |
| `name` | Yes | Max 64 characters. Lowercase letters, numbers, and hyphens only. Must not start or end with a hyphen or contain consecutive hyphens. Must match the parent directory name. |
| `description` | Yes | Max 1024 characters. Non-empty. Describes what the skill does and when to use it. |
| `license` | No | License name or reference to a bundled license file. |
| `compatibility` | No | Max 500 characters. Indicates environment requirements (intended product, system packages, network access, etc.). |
| `metadata` | No | Arbitrary key-value mapping for additional metadata (a map from string keys to string values). |
| `allowed-tools` | No | Space-separated string of pre-approved tools the skill may use. (Experimental) |

> **Minimal example:**
>
> ```markdown SKILL.md
> ---
> name: skill-name
> description: A description of what this skill does and when to use it.
> ---
> ```
>
> **Example with optional fields:**
>
> ```markdown SKILL.md
> ---
> name: pdf-processing
> description: Extract PDF text, fill forms, merge files. Use when handling PDFs.
> license: Apache-2.0
> metadata:
>   author: example-org
>   version: "1.0"
> ---
> ```
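
The required fields and length limits in the table can be checked mechanically. This is a minimal sketch, assuming the frontmatter has already been parsed into a dictionary and that "characters" means Unicode code points; `check_frontmatter` and its messages are hypothetical.

```python
REQUIRED = ("name", "description")
MAX_LENGTH = {"name": 64, "description": 1024, "compatibility": 500}


def check_frontmatter(fields: dict) -> list[str]:
    """Hypothetical helper: return a list of problems (empty if none found)."""
    problems = [f"missing required field: {key}" for key in REQUIRED if key not in fields]
    for key, limit in MAX_LENGTH.items():
        if key not in fields:
            continue  # Absent fields have no length to check.
        value = fields[key]
        # Assumption: len() (Unicode code points) is the intended character count.
        if not isinstance(value, str) or not 1 <= len(value) <= limit:
            problems.append(f"{key} must be a string of 1-{limit} characters")
    return problems
```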

#### `name` field

The required `name` field:

* Must be 1-64 characters
* May only contain Unicode lowercase alphanumeric characters (`a-z`, `0-9`) and hyphens (`-`)
* Must not start or end with a hyphen (`-`)
* Must not contain consecutive hyphens (`--`)
* Must match the parent directory name

> **Valid examples:**
>
> ```yaml
> name: pdf-processing
> ```
>
> ```yaml
> name: data-analysis
> ```
>
> ```yaml
> name: code-review
> ```
>
> **Invalid examples:**
>
> ```yaml
> name: PDF-Processing  # uppercase not allowed
> ```
>
> ```yaml
> name: -pdf  # cannot start with hyphen
> ```
>
> ```yaml
> name: pdf--processing  # consecutive hyphens not allowed
> ```
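
The five `name` rules can be sketched as one pattern plus two comparisons. This sketch assumes the allowed characters are exactly the listed ranges (`a-z`, `0-9`); a validator that accepts other Unicode lowercase letters would need a wider character class. The `is_valid_name` helper is hypothetical.

```python
import re

# Alphanumeric groups joined by single hyphens: this rules out leading,
# trailing, and consecutive hyphens. Assumption: only a-z and 0-9 are allowed.
NAME_PATTERN = re.compile(r"[a-z0-9]+(?:-[a-z0-9]+)*")


def is_valid_name(name: str, directory_name: str) -> bool:
    """Hypothetical helper: check `name` against the naming rules."""
    return (
        1 <= len(name) <= 64
        and NAME_PATTERN.fullmatch(name) is not None
        and name == directory_name  # Must match the parent directory name.
    )
```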

#### `description` field

The required `description` field:

* Must be 1-1024 characters
* Should describe both what the skill does and when to use it
* Should include specific keywords that help agents identify relevant tasks

> **Good example:**
>
> ```yaml
> description: Extracts text and tables from PDF files, fills PDF forms, and merges multiple PDFs. Use when working with PDF documents or when the user mentions PDFs, forms, or document extraction.
> ```
>
> **Poor example:**
>
> ```yaml
> description: Helps with PDFs.
> ```
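
One rough way to compare the two examples is to list the task keywords each one omits. This is an authoring aid only: the `missing_keywords` helper and the keyword list are hypothetical, and the spec does not say that agents match descriptions by substring.

```python
def missing_keywords(description: str, keywords: list[str]) -> list[str]:
    """Hypothetical helper: return keywords absent from `description`."""
    # Assumption: a case-insensitive substring test is a useful rough check.
    text = description.lower()
    return [keyword for keyword in keywords if keyword.lower() not in text]


# Hypothetical keywords an author might expect a PDF skill to cover.
PDF_KEYWORDS = ["pdf", "form", "table", "merge"]
print(missing_keywords("Helps with PDFs.", PDF_KEYWORDS))  # ['form', 'table', 'merge']
```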

#### `license` field

The optional `license` field:

* Specifies the license applied to the skill
* Should be short (either the name of a license or the name of a bundled license file)

> **Example:**
>
> ```yaml
> license: Proprietary. LICENSE.txt has complete terms
> ```

#### `compatibility` field

The optional `compatibility` field:

* Must be 1-500 characters if provided
* Should only be included if your skill has specific environment requirements
* Can indicate intended product, required system packages, network access needs, etc.

> **Examples:**
>
> ```yaml
> compatibility: Designed for Claude Code (or similar products)
> ```
>
> ```yaml
> compatibility: Requires git, docker, jq, and access to the internet
> ```
>
> ```yaml
> compatibility: Requires Python 3.14+ and uv
> ```

> [!NOTE]
>
> Most skills do not need the `compatibility` field.

#### `metadata` field

The optional `metadata` field:

* Is a map from string keys to string values
* Lets clients store additional properties not defined by the Agent Skills spec
* Should use reasonably unique key names to avoid accidental conflicts

> **Example:**
>
> ```yaml
> metadata:
>   author: example-org
>   version: "1.0"
> ```
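
The quotes around `"1.0"` matter: YAML parsers typically read an unquoted `1.0` as a number, which breaks the string-to-string rule. A minimal sketch of that check, assuming `metadata` has already been parsed into a dictionary (the `non_string_entries` helper is hypothetical):

```python
def non_string_entries(metadata: dict) -> list:
    """Hypothetical helper: return keys whose key or value is not a string."""
    # Assumption: `metadata` is the dictionary produced by a YAML parser.
    return [
        key
        for key, value in metadata.items()
        if not isinstance(key, str) or not isinstance(value, str)
    ]


# An unquoted `version: 1.0` would typically arrive as a float.
print(non_string_entries({"author": "example-org", "version": 1.0}))  # ['version']
```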

#### `allowed-tools` field

The optional `allowed-tools` field:

* Is a space-separated string of tools that are pre-approved to run
* Is experimental; support may vary between agent implementations

> **Example:**
>
> ```yaml
> allowed-tools: Bash(git:*) Bash(jq:*) Read
> ```
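
The spec defines the field as a space-separated string, and support for it may vary between agent implementations. This minimal sketch handles the two entry forms shown in the example above, `Tool` and `Tool(scope)`; `parse_allowed_tools` and the term "scope" are hypothetical.

```python
import re

# Matches the two forms in the example: `Tool` or `Tool(scope)`.
TOOL_PATTERN = re.compile(r"(?P<name>[^\s()]+)(?:\((?P<scope>[^()]*)\))?")


def parse_allowed_tools(value: str) -> list[tuple]:
    """Hypothetical helper: return (name, scope) pairs; scope is None if absent."""
    tools = []
    for token in value.split():  # Entries are separated by whitespace.
        match = TOOL_PATTERN.fullmatch(token)
        if match is None:
            raise ValueError(f"unrecognized tool entry: {token!r}")
        tools.append((match["name"], match["scope"]))
    return tools


# [('Bash', 'git:*'), ('Bash', 'jq:*'), ('Read', None)]
print(parse_allowed_tools("Bash(git:*) Bash(jq:*) Read"))
```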

### Body content

The Markdown body after the frontmatter contains the skill instructions. There are no format restrictions. Write whatever helps agents perform the task effectively.

Recommended sections:

* Step-by-step instructions
* Examples of inputs and outputs
* Common edge cases

The agent loads this entire file once it decides to activate the skill, so consider splitting longer `SKILL.md` content into referenced files.
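
A minimal sketch of when splitting may be worthwhile, using the size recommendations from [Progressive disclosure](#progressive-disclosure). The `should_split` helper is hypothetical, and the ratio of 2.5 characters per token is a rough figure for Claude's current tokenizer; real counts depend on the model's tokenizer.

```python
def should_split(text: str, max_lines: int = 500, max_tokens: int = 5000) -> bool:
    """Hypothetical helper: True if SKILL.md text reaches either recommended limit."""
    # About 2.5 characters per token on Claude's current tokenizer, as a crude estimate.
    estimated_tokens = len(text) / 2.5
    return len(text.splitlines()) >= max_lines or estimated_tokens >= max_tokens
```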

## Optional directories

A skill directory may contain any files and directories beyond the required `SKILL.md`. The conventions below are recommendations for organizing common types of content.

### `scripts/`

Contains executable code that agents can run. Scripts should:

* Be self-contained or clearly document dependencies
* Include helpful error messages
* Handle edge cases gracefully

Supported languages depend on the agent implementation. Common options include Python, Bash, and JavaScript.
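
As an illustration of these guidelines, here is a minimal sketch of a self-contained script. The file name `scripts/count_lines.py`, its task, and its exit codes are hypothetical.

```python
"""Hypothetical scripts/count_lines.py. Dependencies: standard library only."""
import sys
from pathlib import Path


def main(argv: list[str]) -> int:
    """Print the number of lines in a UTF-8 text file and return an exit code."""
    if len(argv) != 1:
        print("usage: count_lines.py <file>", file=sys.stderr)
        return 2  # Assumed convention: 2 means incorrect usage.
    path = Path(argv[0])
    try:
        text = path.read_text(encoding="utf-8")
    except OSError as error:  # Missing file, directory, or no permission.
        print(f"error: cannot read {path}: {error.strerror}", file=sys.stderr)
        return 1
    except UnicodeDecodeError:
        print(f"error: {path} is not UTF-8 text", file=sys.stderr)
        return 1
    print(len(text.splitlines()))  # An empty file prints 0.
    return 0
```

To run it from the command line, call `sys.exit(main(sys.argv[1:]))` under an `if __name__ == "__main__":` guard. Sending errors to stderr and returning a non-zero code lets the agent tell a failure from a result.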

### `references/`

Contains additional documentation that agents can read when needed:

* `REFERENCE.md` - Detailed technical reference
* `FORMS.md` - Form templates or structured data formats
* Domain-specific files (`finance.md`, `legal.md`, etc.)

Keep individual [reference files](#file-references) focused. Agents load them on demand, so smaller files consume less context.

### `assets/`

Contains static resources:

* Templates (document templates, configuration templates)
* Images (diagrams, examples)
* Data files (lookup tables, schemas)

## Progressive disclosure

Agents load skills *progressively*, pulling in more detail only as a task calls for it. Skills should be structured to take advantage of this:

1. **Metadata** (\~100 tokens): The `name` and `description` fields are loaded at startup for all skills
2. **Instructions** (\< 5000 tokens recommended): The full `SKILL.md` body is loaded when the skill is activated
3. **Resources** (as needed): Files (e.g. those in `scripts/`, `references/`, or `assets/`) are loaded only when required

Keep your main `SKILL.md` under 500 lines. Move detailed reference material to separate files.
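
The three loading stages can be sketched as follows. The `LazySkill` class is hypothetical, not how any particular agent works, and it assumes well-formed frontmatter with unquoted, single-line `name` and `description` values; a real client would use a YAML parser.

```python
from functools import cached_property
from pathlib import Path


class LazySkill:
    """Hypothetical loader that reads each stage only when it is needed."""

    def __init__(self, root: Path):
        self.root = root
        self.metadata = self._read_metadata()  # Stage 1: read at startup.

    def _read_metadata(self) -> dict[str, str]:
        fields = {}
        with (self.root / "SKILL.md").open(encoding="utf-8") as handle:
            next(handle, None)  # Skip the opening '---' line.
            for line in handle:
                if line.rstrip() == "---":
                    break  # Stop before the body.
                # Assumption: unquoted, single-line `key: value` entries.
                key, _, value = line.partition(":")
                if key in ("name", "description"):
                    fields[key] = value.strip()
        return fields

    @cached_property
    def instructions(self) -> str:
        """Stage 2: the body, read on first access (activation) and then cached."""
        text = (self.root / "SKILL.md").read_text(encoding="utf-8")
        return text.partition("\n---\n")[2]

    def resource(self, relative_path: str) -> str:
        """Stage 3: a bundled text file, read only when requested."""
        return (self.root / relative_path).read_text(encoding="utf-8")
```

With this structure, an inactive skill contributes only its `name` and `description`.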

## File references

When referencing other files in your skill, use relative paths from the skill root:

```markdown SKILL.md
See [the reference guide](references/REFERENCE.md) for details.

Run the extraction script:
scripts/extract.py
```

Keep file references one level deep from `SKILL.md`. Avoid deeply nested reference chains.
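
Since references resolve from the skill root, broken ones are easy to detect. This minimal sketch assumes simple inline Markdown links with no titles or spaces in the target; the `broken_references` helper is hypothetical.

```python
import re
from pathlib import Path

# Assumption: links have the simple form [text](target).
LINK_PATTERN = re.compile(r"\[[^\]]*\]\(([^)\s]+)\)")


def broken_references(root: Path) -> list[str]:
    """Hypothetical helper: list link targets that are absolute or do not exist."""
    text = (root / "SKILL.md").read_text(encoding="utf-8")
    broken = []
    for target in LINK_PATTERN.findall(text):
        if "://" in target or target.startswith(("#", "mailto:")):
            continue  # URLs and in-page anchors are not file references.
        path = target.split("#", 1)[0]  # Drop any fragment.
        if path.startswith("/") or not (root / path).exists():
            broken.append(target)
    return broken
```

Bare paths such as `scripts/extract.py` are not Markdown links, so this sketch does not check them.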

## Validation

Use the [skills-ref](https://github.com/agentskills/agentskills/tree/main/skills-ref) reference library to validate your skills:

```bash
skills-ref validate ./my-skill
```

This command checks that your `SKILL.md` frontmatter is valid and follows all naming conventions.
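
To validate several skills at once, the command can be run in a loop. This is a minimal sketch, assuming `skills-ref` is on your `PATH` and exits with a non-zero status when validation fails; the `validate_all` helper is hypothetical.

```python
import subprocess


def validate_all(skill_dirs, command=("skills-ref", "validate")) -> list:
    """Hypothetical helper: run `command` on each directory, return the failures."""
    failed = []
    for skill_dir in skill_dirs:
        # The command's own output is passed through to the terminal.
        result = subprocess.run([*command, str(skill_dir)], check=False)
        # Assumption: a non-zero exit status signals a validation failure.
        if result.returncode != 0:
            failed.append(skill_dir)
    return failed
```

For example, `validate_all(["./my-skill"])` would return an empty list if the skill passes.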